All resources

Every use case, tutorial, and course in Claude Academy, in one place.

331 resources

AI capabilities and limitations

Build an accurate mental model of what large language models can and cannot do: next-token prediction, knowledge, working memory, steerability, and context limits.

Course · 13 lessons · 1 quiz · 3.5 hr

AI Fluency for builders

This course helps builders develop AI fluency, increasing their impact and efficiency while still owning the full arc from problem to shipped solution.

Course · 9 lessons · 1 quiz · 3 hr

AI Fluency for creative work

This course helps creative professionals develop AI fluency so they can make intentional, analysis-driven decisions about using AI in their practice while protecting what makes their work theirs.

Course · 8 lessons · 1 quiz · 5 hr

AI Fluency for educators

Helps faculty, instructional designers, and education leaders apply the 4D AI Fluency framework to course design, learning materials, and teaching practice.

Course · 4 lessons · 1 quiz · 1.5 hr

AI Fluency for nonprofits

Build practical AI collaboration skills for nonprofit work using the 4D Framework: Delegation, Description, Discernment, and Diligence. Covers research, writing, data analysis, and organization-wide AI adoption while staying true to your mission and values.

Course · 9 lessons · 1 quiz · 4 hr

AI Fluency for pK-12 Train the Trainer

This course prepares pK–12 educators to lead AI fluency training for their colleagues. It equips them with a ready-to-run workshop kit that is grounded in the 4D Framework and stays true to educators' mission and values.

Course · 4 lessons · 45 min

AI Fluency for pK–12 educators

Helps pK–12 educators build practical AI fluency through the 4D Framework, supporting student learning while staying true to their mission and values. Created in partnership with Teach For America.

Course · 10 lessons · 1 quiz · 3 hr

AI Fluency for Scientists (beta)

A structured program that teaches you to approach your scientific work with AI fluency.

Course · 40 lessons · 3 hr

AI Fluency for small businesses

Helps small business owners and staff build practical AI collaboration skills using the 4D Framework: Delegation, Description, Discernment, and Diligence. Applies the framework to everyday business tasks like research, handling customer data, and operations while staying true to the business's mission and values.

Course · 8 lessons · 1 quiz · 3.5 hr

AI Fluency for students

Helps students build AI fluency for learning, career planning, and academic success through responsible AI collaboration. Applies the 4D Framework (Delegation, Description, Discernment, Diligence) to student life.

Course · 5 lessons · 1 quiz · 3 hr

AI Fluency: Framework and foundations

Learn to collaborate with AI effectively, efficiently, ethically, and safely using the 4D Framework: Delegation, Description, Discernment, and Diligence.

Course · 14 lessons · 1 quiz · 4 hr

Building effective human-agent teams (beta)

Explore the benefits of moving from single-player to multiplayer AI and learn how to prepare your team for the shift.

Course · 5 lessons · 1 quiz · 45 min

Building with the Claude API

Covers the full range of working with Anthropic models through the Claude API: prompting, tool use, RAG, agents, MCP, and production patterns.

Course · 67 lessons · 8 quizzes · 9 hr

Claude 101

Learn to use Claude for everyday work, from your first conversation and effective prompting to projects, artifacts, skills, and connected tools.

Course · 13 lessons · 1 quiz · 2.5 hr

Claude Code 101

Use Claude Code on your codebase, so tasks that took an afternoon can fit in one session.

Course · 12 lessons · 1 quiz · 1.5 hr

Claude Code in action

Run long, hands-off Claude Code sessions you can trust: steer, configure, automate, and verify.

Course · 9 lessons · 1 quiz · 1 hr

Claude on Google Cloud

Working with Anthropic models through Google Cloud's Agent Platform: setup, prompting, tool use, RAG, agents, and production deployment patterns.

Course · 66 lessons · 9 quizzes · 8.5 hr

Claude Platform 101

Build on the Claude Platform from your first API call, so Claude can become part of your product.

Course · 13 lessons · 1 quiz · 1.5 hr

Claude with Amazon Bedrock

Integrating and deploying Claude through Amazon Bedrock: API implementation, tool use, RAG pipelines, agents, and production-ready applications on AWS.

Course · 65 lessons · 8 quizzes · 8 hr

Deploying Claude Enterprise with confidence: The five decisions that shape your rollout

Make the five decisions that shape how Claude works for your organization (Structure & Identity, Access, Governance, Spend, and Visibility) and record them in a rollout plan you keep.

Course · 14 lessons · 1 quiz · 2.5 hr

Introduction to agent skills

Teach Claude Code your standards once with skills, so it applies them consistently.

Course · 6 lessons · 1 hr

Introduction to Claude Cowork

Delegate multi-step work to Claude in Cowork: set up workspaces, give context, run task loops, and use plugins for research, documents, and browser tasks.

Course · 14 lessons · 1 quiz · 2.5 hr

Introduction to Claude Tag

Claude Tag brings Claude into your team's Slack workspace. Learn where to hand it work, how to steer and correct it, and which habits help you and your team get more from it over time.

Course · 11 lessons · 1 quiz · 2.5 hr

Introduction to evals

Build a small eval on your own data to choose a Claude model and prompt from evidence.

Course · 4 lessons · 1 quiz · 1 hr