Courses
Courses on working with AI, building with Claude, and the Model Context Protocol (MCP).
Start your journey
Claude 101
13 lessons · 1 quiz · 2.5 hr · Completion badge
Claude Code 101
12 lessons · 1 quiz · 1.5 hr · Completion badge
Introduction to Claude Cowork
14 lessons · 1 quiz · 2.5 hr · Completion badge
Introduction to Claude Tag
11 lessons · 1 quiz · 2.5 hr · Completion badge
Claude Platform 101
13 lessons · 1 quiz · 1.5 hr · Completion badge
Learn the products
Claude Code in action
9 lessons · 1 quiz · 1 hr · Completion badge
Introduction to Model Context Protocol
10 lessons · 1 quiz · 1 hr · Completion badge
Model Context Protocol: Advanced topics
11 lessons · 1 quiz · 1.5 hr · Completion badge
Introduction to subagents
4 lessons · 45 min
Introduction to agent skills
6 lessons · 1 hr
The AI-native SDLC playbook
14 lessons · 1.5 hr
Deploying Claude Enterprise with confidence: The five decisions that shape your rollout
14 lessons · 1 quiz · 2.5 hr · Completion badge
Become AI fluent
AI Fluency: Framework and foundations
14 lessons · 1 quiz · 4 hr · Completion badge
AI capabilities and limitations
13 lessons · 1 quiz · 3.5 hr · Completion badge
Building effective human-agent teams (beta)
5 lessons · 1 quiz · 45 min · Completion badge
AI Fluency for Scientists (beta)
40 lessons · 3 hr
AI Fluency, for your world
For builders
9 lessons · 1 quiz
For creative work
8 lessons · 1 quiz
For educators
4 lessons · 1 quiz
For pK–12 educators
10 lessons · 1 quiz
For pK–12 Train the Trainer
4 lessons
For facilitators
7 lessons · 1 quiz
For nonprofits
9 lessons · 1 quiz
For small businesses
8 lessons · 1 quiz
For students
5 lessons · 1 quiz
Build with the API
Building with the Claude API
67 lessons · 8 quizzes · 9 hr · Completion badge
Tool use with the Messages API
9 lessons · 1 quiz · 1.5 hr · Completion badge
Introduction to evals
4 lessons · 1 quiz · 1 hr · Completion badge
Claude with Amazon Bedrock
65 lessons · 8 quizzes · 8 hr · Completion badge
Claude on Google Cloud
66 lessons · 9 quizzes · 8.5 hr · Completion badge