Use cases
Browse practical examples across research, writing, coding, analysis, and everyday tasks, whether you're working solo or with a team.
Claude.ai
Claude Cowork
More ways to use Claude
Clean up promotional emails (Claude in Chrome, 15 min)
Compare products across sites (Claude in Chrome, Personal, 15 min)
Log sales calls to your CRM (Claude in Chrome, Sales, 10 min)
Organize files in Google Drive (Claude in Chrome, Personal, 15 min)
Prepare and plan from your calendar (Claude in Chrome, 10 min)
Pull metrics from analytics dashboards (Claude in Chrome, Product, 10 min)